In this lesson

By the end, you’ll be able to:
  • Decide when a DM is the right place for a piece of work
  • Name what Claude can and cannot access in a DM
  • Set up a routine that posts to you alone

If you want Claude to act under your own account, in your own tools, on work only you will see, start with Claude in a DM. Here Claude works as an extension of you in your own tools; in a channel it works under its own name (lesson 3). A DM is also the easiest place to try things before anyone else sees them.

What you can do in a DM

Use DMs with Claude for personal work on your own data, when you don't want it posted to any channel. In a DM, you can:

  • Have Claude work as you: Claude runs on your own Claude account with your connectors, so it can read your calendar, email, and files.
  • Try things before anyone sees them: shape a draft in private, or ask something you would rather not post in a channel.
  • Catch up on a public channel: name the channel and Claude searches it for you, without you posting there.
  • Set up routines for yourself: scheduled work, such as a morning brief, that posts to you alone.

Get familiar with what Claude can do for you

A DM is a good place to find out what Claude knows and what it can do for your work. Start by asking it directly:

What do you know about me, and what sorts of things can you do for my work?

What can you access from here?

What Claude can use in your DMs

In a DM, Claude can draw on:

  • Your daily tools: your calendar, email, and files, through your own connectors.
  • Information across your workspace: any public channel in the workspace, by search, when you name it.
  • Anything you bring to the conversation: file attachments, images, or what you paste into the thread.

Put together, these make a DM good for work that draws on your own tools, public channels, and whatever you bring to the thread.

Protecting your privacy and data

Trusting Claude to act on your behalf

In a DM, Claude can take action on your behalf. A few things to know before you let it:

  • What Claude learns here stays separate: it is kept to this DM and never added to the notes Claude shares across the workspace.
  • Claude uses your connectors only for what you ask: you can disconnect any of them from your Claude account's connector settings.
  • Anything Claude does in your tools is done under your name: review before you let it send or change something.
  • Your DM is not visible to any channel: nothing you do here reaches the team's channels, and a channel's connections stay with that channel.

When to use a channel instead

A DM keeps the work with you. That is the point of it, and also its limit:

  • Nobody else can see or continue it: a colleague cannot add what they know, correct Claude's answer, or pick the task up while you are away. If you paste the result into a channel later, Claude does not learn from any corrections made to it there.
  • Claude works from your own tools: your connectors and what you paste. The systems connected to a team channel, like the CRM or the tracker, are not available here, so questions about them get less complete answers.
  • What it learns stays with you: a preference or correction saved in a DM shapes only your DM; the same one given in a public channel helps everyone in that channel.

When any of these matter, ask in a channel. Lesson 5 helps you decide.

Try it

Think of an assistant who has read everything before you sit down, knows what is waiting on you, and has already started the small things. That is the routine you set up here, built from the channels you follow.

Set up a morning brief with Claude

In a DM with Claude · 10 minutes, then a minute each morning

  1. Open a DM with Claude and say hello: if it asks you to connect your Claude account, follow the prompt.

  2. Tell it which channels matter to you: name the channels where your work happens and the people whose messages matter most. Or, to have Claude work it out, copy this in:

    @Claude search the workspace and tell me what you find about me, my work and my priorities, then propose the channels you should watch for me.

    Claude comes back with a proposed list of channels to follow.

  3. Ask for the brief: send one message in your DM that says when to post it, what to watch, and what to bring back.

  4. Sharpen it when the first one arrives: reply in its thread with what would make it more useful, such as the format ("more scannable, always include links"), something to track over time ("each week, count how many questions in #sales-requests went unanswered for a day"), or what to prioritize ("messages from [names] first; skip routine posts in [channel]"). Then ask Claude to update the routine with those changes.

Done when: a brief has arrived in your DM and you have tailored it once so the next one fits how you like to work.

Claude's memory from your DM is available only to you. If you hit an error, the troubleshooting docs can help.

Before you move on

Key takeaway: a DM is you and Claude, working under your name, with your own tools; good for questions, tasks, or responsibilities that belong only to you.

After practicing: a morning brief will arrive in your DM, and you will have tailored it once so the next one fits how you like to work.