Claude in a private channel

Lesson 4 · 10 min

In this lesson

By the end, you’ll be able to:
  • Decide when a private channel is the right place for sensitive work
  • Explain how Claude stays inside a private channel's boundary
  • Explain why what Claude learns in a private channel stays with its members

Some of your work includes information only specific people should see, such as people matters, finance, legal work, or a customer escalation with confidential details. You already keep that work in a private channel, and Claude keeps the same boundary.

What you can do in a private channel

If you want the same help Claude gives a team in a public channel, but on work only a specific group should see, ask Claude in that group's private channel.

  • The same channel work, for members only: everything lesson 3 describes works here for the channel's members, including threads anyone in the group can correct or continue, this channel's history and connected tools, untagged replies, and routines.
  • Tools connected for members only: a tool can be connected to this channel alone, the same way tools are connected to a public channel. For example, your billing system may be connected to a private finance channel. Only the channel's members can have Claude use it, and Claude can do only what the account created for it is allowed to do. That account is kept to the least access the work needs.
  • What the workspace has already taught Claude: Claude can draw on the workspace notes it has saved in public channels, but nothing from this channel is added to them.
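
The tool rule above can be read as three checks that must all pass: the person asking is a member, the tool is connected to this channel, and the tool's account allows the action. Here is a minimal sketch of that reading. It is a teaching model, not Claude's actual implementation or API; every class, function, member name, and action name in it is hypothetical.

```python
from dataclasses import dataclass, field


# Hypothetical model for illustration only, not Claude's real implementation.
@dataclass(frozen=True)
class Tool:
    name: str
    allowed_actions: frozenset  # what the account created for Claude may do


@dataclass
class PrivateChannel:
    name: str
    members: set
    tools: dict = field(default_factory=dict)  # tool name -> Tool


def can_use(channel, requester, tool_name, action):
    """Return True if a request made in `channel` may run `action` on the tool."""
    if requester not in channel.members:
        return False  # only members can have Claude act here
    tool = channel.tools.get(tool_name)
    if tool is None:
        return False  # the tool is not connected to this channel
    return action in tool.allowed_actions  # limited to the account's access


# Hypothetical finance channel with a read-only billing account.
billing = Tool("billing", frozenset({"read_invoice"}))
finance = PrivateChannel("finance", {"ana", "ben"}, {"billing": billing})

print(can_use(finance, "ana", "billing", "read_invoice"))  # True
print(can_use(finance, "ana", "billing", "issue_refund"))  # False
print(can_use(finance, "kim", "billing", "read_invoice"))  # False
```

In this sketch, the second request fails even though it comes from a member, because the billing account was never given refund access.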

Protecting your privacy and data

The channel's boundary is Claude's boundary

A private channel's boundary applies to Claude the way it applies to people.

  • Only members can have Claude read or act here: from any other channel or DM, Claude behaves as if this channel, its tools, and its memory do not exist. Its replies here are visible only to the channel's members.
  • What Claude learns here is saved to this channel only: Claude saves it to this channel's notes and never to workspace notes, so confidential context cannot surface in someone else's channel.
  • Tools connected here are for members only, with the access they were given: whatever Claude's account in a tool can read is available to every member through Claude, so the member list is the access list. Keep it tight.
  • Every action is attributable: Claude acts under its own account in the team's connected tools, so each tool's own log shows what Claude did and when. See "How agent identity works" for details.
  • Guests and shared channels are handled by your admin: whether Claude answers in a channel with guests, or in one shared with another company, is an admin setting (see "guest channels"). Where it does answer, Claude keeps to that channel and does not search the rest of the workspace from there.
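
The memory rule above works in one direction: workspace notes flow into a private channel, but a private channel's notes never flow out. A minimal sketch of that one-way flow follows, where a public channel saves to its own channel notes, or to workspace notes for something that applies across the workspace, and leaving out guest and shared channels. The NoteStore class, its methods, the channel names, and the notes are all hypothetical, not Claude's actual storage design.

```python
# Hypothetical model for illustration only, not Claude's real storage design.
class NoteStore:
    def __init__(self):
        self.workspace = []  # workspace notes, added from public channels
        self.channels = {}   # channel name -> that channel's notes

    def save(self, channel, is_private, note, workspace_wide=False):
        if is_private or not workspace_wide:
            # Private notes go to the channel only, never to workspace notes.
            # A public channel's own notes also stay in that channel.
            self.channels.setdefault(channel, []).append(note)
        else:
            # Public-channel notes that apply across the workspace are workspace notes.
            self.workspace.append(note)

    def visible_from(self, channel):
        # A channel sees workspace notes plus its own channel notes, if any.
        return self.workspace + self.channels.get(channel, [])


store = NoteStore()
store.save("general", is_private=False, note="style guide", workspace_wide=True)
store.save("finance", is_private=True, note="budget draft")

print(store.visible_from("finance"))  # ['style guide', 'budget draft']
print(store.visible_from("general"))  # ['style guide']
```

In this sketch, the lookup depends on the channel where the request is made, not on who makes it, so a finance member asking from another channel still does not see the budget draft.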

Try it

Run one sensitive task in its private channel

In a private channel you are in · 10 minutes

  1. Pick a recurring task that belongs in a private channel. If Claude is not already a member, add it there with /invite @Claude.
  2. Ask: "@Claude what can you access from this channel?"
  3. Run the task.

Done when: the reply is visible only in that channel and uses only what that channel holds.

Before you move on

Key takeaway: a private channel's boundary is Claude's boundary. Claude does the same work there and keeps it to the channel's members.

After practicing: you will have run one sensitive task in a private channel, visible only to its members.