Claude in a public channel

Lesson 3 · 15 min

In this lesson

By the end, you’ll be able to:
  • Describe how colleagues build on work in a public channel
  • Explain how what Claude learns in a public channel is shared with everyone in it
  • Have Claude use one connected tool and check the result

Ask Claude in a public channel when you want it to use your team's tools on work that others can see, correct, and continue. What Claude learns there helps everyone in the channel, so when more than one place would do, choose the public channel.

What you can do in a public channel

In a public channel, Claude has access to your team's tools and can be shaped by anyone there, through that channel's instructions and corrections.

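A few key things change from a DM: everyone in the channel sees the work, colleagues can steer it, the team's tools are in reach, and what Claude learns helps the whole channel.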

In the illustration below, pick a team to watch one piece of work run in its channel: the request, the tools Claude reaches, the artifacts it posts back, and the team steering it.

[Interactive illustration: one piece of work running in a team's channel]

What Claude can use in a public channel

On top of what it can do anywhere (lesson 1), Claude can see this channel's full history, including messages from before Claude was added, and use any tools connected to this channel. Whoever sets up Claude Tag decides which tools each channel is connected to, and those tools work the same for everyone who asks there. By default, you do not need a Claude account to tag Claude in a channel; the organization covers the work.

What connections add

A channel can be connected to tools your team already uses, like GitHub, Google Drive, your CRM, or the team calendar. These are called connections, and whoever manages Claude Tag for the channel sets them up. With them, Claude can move straight from the discussion to the work. With the right tools connected, Claude can take on tasks like these:

  • Sales: pull the account from the CRM before a call
  • Data: run the warehouse query that answers the question in the thread
  • Support: draft the reply on a support ticket
  • Engineering: open the pull request for the fix the team just agreed on

In these tools Claude acts as itself, under its own account, with the access the channel was given. Connections open up a different set of use cases for each channel type and job function; the use-case library has examples for each.

Your own connectors, for your requests

Where this feature is available to your organization, Claude can also use the personal connectors you have set up in your own Claude account, like your calendar, inbox, or issue tracker, when a request you make in the channel needs them. For example, post "@Claude add Thursday's launch review to my calendar" in the team channel, and Claude can do that for you.

In those tools Claude works under your name, the same as in a DM. Claude shows you a prompt that only you can see before it uses your personal connectors in a channel:

  • Allow: Claude posts its responses directly. It first checks each response and holds any that look sensitive for you to review. The check can miss things.
  • Allow with review: Claude shows you every response to approve before it posts.
  • Don't allow: Claude does not use your connectors for this request.

On the Enterprise plan, an Owner of your Claude organization can remove one of the two Allow choices. What Claude posts back is visible to everyone in the channel, like any other reply.
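
The three choices can be read as a small decision rule. Here is a minimal Python sketch of that rule as this lesson describes it, not Claude's actual implementation. The names Choice, route_response, and keyword_check are hypothetical, and the keyword list is an assumed stand-in for whatever sensitivity check Claude really runs.

```python
from enum import Enum
from typing import Callable


class Choice(Enum):
    """Hypothetical names for the three options in the prompt."""
    ALLOW = "Allow"
    ALLOW_WITH_REVIEW = "Allow with review"
    DONT_ALLOW = "Don't allow"


def route_response(choice: Choice, response: str,
                   looks_sensitive: Callable[[str], bool]) -> str:
    """Return what happens to one response that draws on your connectors."""
    if choice is Choice.DONT_ALLOW:
        return "connectors not used"
    if choice is Choice.ALLOW_WITH_REVIEW:
        return "held for review"  # every response waits for your approval
    # Allow: only responses flagged by the check are held.
    return "held for review" if looks_sensitive(response) else "posted"


def keyword_check(text: str) -> bool:
    """Assumed stand-in check: flags text containing a few fixed words."""
    return any(word in text.lower() for word in ("salary", "password"))


print(route_response(Choice.ALLOW, "Salary review at 3pm", keyword_check))       # held for review
print(route_response(Choice.ALLOW, "Pay raise talk at 3pm", keyword_check))      # posted
print(route_response(Choice.ALLOW_WITH_REVIEW, "Lunch at noon", keyword_check))  # held for review
```

The second call shows what a miss looks like: the message is sensitive, but the check does not flag it, so it posts to the channel. Allow with review is the choice that does not depend on the check.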

Protecting your privacy and data

Whose access Claude is using

In a channel, Claude works with one of two kinds of access. In the team's connections it has its own account and acts as itself, so the team can see who did what. In your connectors it acts under your name, and only for you.

  • In a team connection, Claude can do only what Claude's own account in that tool allows: your admin sets up that account, and anything Claude does there appears under Claude's account, not your name.
  • Anyone in the channel can use a team connection at the level of access Claude's account has: for example, if that account can make changes in your issue tracker, anyone here can ask Claude to update a ticket; if it can only read, Claude can look tickets up but not change them. See "How channel access works" for more.
  • Your personal connectors serve only your requests: Claude acts under your name in those tools, including making changes, and no one else in the thread can direct that work.
  • You can stop a task that is using your connectors: select Stop under Claude's message saying it is going to use your connectors.
  • Claude has no reach into anyone else's private channels or DMs: it cannot read them from here.

Everyone in the channel sees the work, so restricted information belongs in a private channel (lesson 4) and work only you should see in a DM (lesson 2).
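
One way to keep the two kinds of access straight is to ask, for each request, whose name the action would appear under. The sketch below models that question using only the rules in this section. Tool, acting_identity, and the people and tools in the example are hypothetical, and it assumes you have already allowed Claude to use your connectors.

```python
from dataclasses import dataclass
from typing import Optional


@dataclass(frozen=True)
class Tool:
    """Hypothetical model of a tool Claude can reach from a channel."""
    name: str
    can_write: bool              # whether the account in this tool may make changes
    owner: Optional[str] = None  # None: team connection; a name: personal connector


def acting_identity(tool: Tool, requester: str, wants_change: bool) -> Optional[str]:
    """Return the name the action appears under, or None if it is not permitted."""
    # A personal connector serves only its owner's requests.
    if tool.owner is not None and tool.owner != requester:
        return None
    # Claude cannot exceed what the account in that tool allows.
    if wants_change and not tool.can_write:
        return None
    # Team connection: Claude's own account. Personal connector: the owner's name.
    return "Claude" if tool.owner is None else tool.owner


# Hypothetical tools and people, for illustration only.
tracker = Tool("issue tracker", can_write=False)
calendar = Tool("calendar", can_write=True, owner="Ana")

print(acting_identity(tracker, "Ben", wants_change=False))  # Claude
print(acting_identity(tracker, "Ben", wants_change=True))   # None
print(acting_identity(calendar, "Ana", wants_change=True))  # Ana
print(acting_identity(calendar, "Ben", wants_change=True))  # None
```

For a team connection, the result depends on the account's access and not on who asked. For a personal connector, who asked is the first thing that matters.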

Try it

Have Claude fetch one real record

In your workspace, in the channel where your work happens · 10 minutes

  1. Ask "@Claude what can you access from this channel?"

  2. Pick one tool or data source from its list. If a tool you need is missing, ask whoever manages Claude Tag for the channel to connect it.

  3. Have Claude fetch one real item from it: tag @Claude in the channel and name the tool and the item you want.

  4. Open that item at its source and compare: is Claude's version current, is anything you can see there missing, and did Claude say where each figure came from? If something is off, say so in the thread and watch Claude correct it.

  5. If a colleague is around, ask them to reply in the thread with one correction and watch Claude apply it; that is the part a DM cannot do.

Done when: you've compared what Claude retrieved against the source, and told it about anything that didn't match.
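
You can do the comparison in step 4 by eye, but it comes down to three questions per field. This short sketch spells them out, assuming you have copied the source record and Claude's version into dictionaries by hand. The function compare and the ticket fields are hypothetical.

```python
def compare(source: dict, retrieved: dict, cited: set) -> dict:
    """Check Claude's version of a record against the source (hypothetical helper)."""
    return {
        # In the source, but absent from Claude's version.
        "missing": sorted(k for k in source if k not in retrieved),
        # In both, but the values differ (for example, Claude's copy is out of date).
        "different": sorted(k for k in source
                            if k in retrieved and source[k] != retrieved[k]),
        # Reported by Claude without saying where the value came from.
        "uncited": sorted(k for k in retrieved if k not in cited),
    }


# Hypothetical support ticket, for illustration only.
source = {"status": "closed", "owner": "Dana", "priority": "high"}
retrieved = {"status": "open", "owner": "Dana"}

report = compare(source, retrieved, cited={"status"})
print(report)
# {'missing': ['priority'], 'different': ['status'], 'uncited': ['owner']}
```

Each non-empty list is something to raise in the thread.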

Before you move on

Key takeaway: in a channel, the work belongs to the team. Others steer it, the team's tools are in reach, and what Claude learns helps everyone in the channel.

After practicing: you will know what this channel can access, and you will have checked one real record that Claude fetched from a connected tool against its source.