Claude Academy
Quiz 1 of 1 · Introduction to Claude Tag
Course quiz
Quiz · 15 min

Get started with Claude Tag
  Tag Claude to see what you can do
  Claude in a DM
  Claude in a public channel
  Claude in a private channel
  Pick the right place for the work

Shape how Claude works in your channels
  Refine Claude's work through memory and instructions
  Proactivity: let Claude reply without being tagged
  Put recurring work on a schedule

Run one task well
  Write a request Claude can work with

Expand Claude's ownership to larger tasks and ongoing work
  Expand what Claude owns
  Review your team's habits

Check your understanding
  Course quiz
  Completion badge