What these features add up to
Throughout this course, you have been deepening how Claude understands your work.
- Connections showed Claude what tools your team uses and what information is at hand (lesson 3).
- Corrections, through memory and channel instructions, taught Claude how your team thinks (lesson 6).
- Untagged replies taught Claude when to act on its own initiative (lesson 7).
- Routines taught Claude when to start work without being asked (lesson 8).
Together, these give Claude your team's context, let your colleagues shape its work, and keep it working toward a goal for weeks, not only for one request.
You can see and manage these features on the channel's Configure page, which opens from the Configure link under any Claude reply. Each channel has its own page. Any full member of the channel who is signed in to your organization's Claude account can open it; what you can change there depends on how your organization has set it up.
From tasks to an ongoing job
Claude can run independently across multiple channels, doing work that used to require repeated prompts from you. With Claude in several channels and several tasks running at once, you can delegate and steer work at the level of a team rather than one task at a time.
Over time, as you verify more of Claude's work and come to trust what it produces, you can hand it larger pieces of work, or whole projects that involve more continuous effort and decision-making.
Your role shifts from task-by-task direction to setting goals and directing larger projects. You set the standard once, Claude handles the routine cases, and you review only the decisions that matter. Your attention is now the limiting factor, so ask Claude to group its questions and to bring each decision with a recommendation. This is what teams at Anthropic do: delegate work in bounded ways, keep human judgment for the calls that need it, and improve the system as Claude learns what works (Building effective human-agent teams).
Try it
Hand over one ongoing job
In a channel for this work · ongoing; first check after a few days
Pick something you keep healthy over time, like a launch, a stream of decisions, or a resource people depend on. For a launch, that means Claude watches the tracker and the channels, works out why something is stuck, finds what is missing, and brings you the decisions only you can make.
- Give the work a channel: create or pick one where this work will live; you and Claude both post there.
- Connect what Claude needs to read: the tracker, the channels where the work happens, the docs where decisions land (lesson 3). Ask "what can you access from here?" to confirm.
- Tell Claude the goal, what it owns, and which decisions to check with you on: the goal is the channel's north star, one measurable outcome that a person sets. With a goal to work toward, Claude can propose work, not only respond when something is stuck. Include something like this in your message to Claude:
  "The goal: we launch on October 14 with no open blockers. You own keeping us unblocked until then. Read the tracker and these channels. When something is stuck, find out whether we need information or a decision. Get the information yourself. Bring me anything about scope, timeline, or a real trade-off, grouped twice a week."
- Correct Claude as it goes: when it surfaces something useful or misses something, say so in the thread and save the pattern (lesson 6).
Done when: the ownership message is posted in the channel, Claude has acted on it once without being asked, and it has brought you one decision instead of making it.
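You do not need code to hand over a job, but it can help to see the sample ownership message as a sorting rule. This is a minimal sketch of that rule, not how Claude works internally. The names (Blocker, triage, RESERVED_TOPICS) and the sample blockers are hypothetical, and it assumes Claude handles any decision outside the three topics you reserved.

```python
from dataclasses import dataclass

# Topics the sample message reserves for a person.
RESERVED_TOPICS = {"scope", "timeline", "trade-off"}


@dataclass
class Blocker:
    """Hypothetical record of one stuck item."""
    title: str
    needs: str  # "information" or "decision"
    topic: str
    recommendation: str = ""


def triage(blockers):
    """Split blockers into titles Claude owns and a digest grouped by topic."""
    claude_owns, digest = [], {}
    for item in blockers:
        if item.needs == "decision" and item.topic in RESERVED_TOPICS:
            # Reserved decisions go to the person, each with a recommendation.
            entry = f"{item.title} (recommend: {item.recommendation})"
            digest.setdefault(item.topic, []).append(entry)
        else:
            # Missing information is Claude's to get. Assumption: decisions
            # outside the reserved topics are routine and also stay with Claude.
            claude_owns.append(item.title)
    return claude_owns, digest


# Hypothetical sample data.
blockers = [
    Blocker("Missing QA sign-off date", "information", "timeline"),
    Blocker("Cut the export feature?", "decision", "scope", "cut it"),
    Blocker("Which ticket template?", "decision", "process", "keep ours"),
]

claude_owns, digest = triage(blockers)
print(claude_owns)  # ['Missing QA sign-off date', 'Which ticket template?']
print(digest)       # {'scope': ['Cut the export feature? (recommend: cut it)']}
```

The else branch is the part to check in your own message. If you want Claude to ask about decisions you did not list, say so rather than leaving it to infer the default.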
Before you move on
Key takeaway: extend trust one step at a time for each kind of task, moving from tasks you check to an ongoing job Claude runs, with clear lines on which decisions come back to you.
After practicing: you will have written down one ongoing responsibility for Claude in a channel it reads, including what it decides and what it brings to you.