Pick the right place for the work

Lesson 5 · 10 min

In this lesson

By the end, you’ll be able to:
  • Decide where a piece of work goes
  • Explain why public channels are the default place to work with Claude
  • Place four requests where they belong

Deciding where to ask

Because Claude sits in your workspace like any teammate, you can decide where to ask it the same way you would decide where to ask a person. If you would DM a teammate about it, DM Claude. If it is for a specific group, ask in that group's private channel. If anyone on the team could use it, ask in the public channel where that work happens.

Where you ask also decides who else the work helps. In a public channel, colleagues can read the answer instead of asking again, and corrections Claude saves there improve its later replies for everyone in the channel. In a DM, the answer and the corrections both stay with you. So when more than one place would do, choose the public channel.

When more than one place fits, use the public channel

A public channel gives you a few things a DM cannot:

  • Other people can build on the work: a colleague who sees the thread can add context you did not have, correct a detail, or carry the task on while you are away. Claude reads every one of those replies.
  • What Claude learns helps the whole channel: a correction Claude saves in a public channel goes to the channel's notes, which Claude draws on for everyone there.
  • Setup is done once and serves everyone: the tools connected to a channel, its instructions and its routines work for everyone in it. Each addition makes the next request shorter and the result better.
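
One way to picture the point about saved corrections is a toy model in which each place keeps its own notes and only the people in that place benefit from them. This is a minimal sketch of the idea, not how Claude actually stores memory. The Place class, its methods, the channel name and the people are all hypothetical.

```python
from dataclasses import dataclass, field


# Hypothetical toy model for illustration; not Claude's real memory system.
@dataclass
class Place:
    name: str
    members: set[str]
    notes: list[str] = field(default_factory=list)

    def save_correction(self, text: str) -> None:
        # A correction is stored with the place where it was made.
        self.notes.append(text)

    def notes_for(self, person: str) -> list[str]:
        # Assumption: only people in this place benefit from its notes.
        return list(self.notes) if person in self.members else []


# Hypothetical places and people.
channel = Place("#reports", {"ana", "ben"})
dm = Place("ana's DM", {"ana"})

# Ana makes the same correction in both places.
channel.save_correction("Report revenue in euros")
dm.save_correction("Report revenue in euros")

print(channel.notes_for("ben"))  # ['Report revenue in euros']
print(dm.notes_for("ben"))       # []
```

In this sketch the same correction reaches Ben when Ana makes it in the channel, and does not reach him when she makes it in her DM.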

A DM is right for work that is only yours, and a private channel for work that is only a group's. Used for anything else, they hide work that did not need to be private.

Decide where one piece of work goes

Start from who the work is for: only you, a specific group, or anyone on the team.
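
The decision can be sketched as two yes-or-no questions, asked from the widest audience to the narrowest. This is a minimal sketch, assuming you can answer both questions up front. The function name and its parameters are hypothetical and are not part of any Claude feature.

```python
# Hypothetical helper that mirrors the lesson's rule of thumb.
def choose_place(team_could_use: bool, for_specific_group: bool) -> str:
    # Checked first, so the public channel wins when more than one place fits.
    if team_could_use:
        return "public channel"
    # Work that belongs to one group goes in that group's private channel.
    if for_specific_group:
        return "private channel"
    # Whatever is left is only yours.
    return "DM"


print(choose_place(team_could_use=False, for_specific_group=False))  # DM
print(choose_place(team_could_use=False, for_specific_group=True))   # private channel
print(choose_place(team_could_use=True, for_specific_group=True))    # public channel
```

The order of the checks carries the tie-break: a request that came from one group but could help anyone on the team still lands in the public channel.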

To recap

  • In any place (public channel, private channel or DM), Claude can do the basics from lesson 1.
  • What differs by place is who else takes part in the work, which tools Claude can use, and where it keeps what it learns.
  • Lesson 6 covers that last part: memory, channel instructions, and how to shape both.
  • To check what applies where you are, ask Claude: "What can you access from here?"

Try it

Before you move on

Key takeaway: ask Claude where you would ask a teammate; when more than one place fits, choose the public channel.

After practicing: you will have placed four requests where they belong and seen what happens next in each place.