Proactivity: let Claude reply without being tagged

Lesson 7 · 15 min

In this lesson

By the end, you’ll be able to:
  • Keep one kind of work in a channel so Claude learns that job
  • Tell Claude which messages to pick up without an @-mention
  • Turn untagged replies off or on for a channel or one thread

Keep one kind of work in each channel

When you add Claude to a channel, what it knows comes from that channel: its history, the instructions and memory saved there, and the tools connected to it. Keep one kind of work in a channel, with the tools that fit it, and Claude learns that job well. That is what makes it a specialist for the channel.

Let Claude reply without being tagged

Claude reads the channel continuously, so it can recognize when a message asks something it can answer or describes work it can pick up. With proactivity controls you can let it reply to those messages without anyone @-mentioning it. A focused channel is what makes this useful: when the channel is about one job, Claude can tell which messages are its work and which to leave alone.

  • When automatic replies are on for the channel, Claude weighs each message and decides whether to jump in.
  • You can guide that decision by instructing Claude in the channel. For instance, specify which messages deserve a reply without a direct tag and which ones to stay out of.

@Claude remember for this channel: when someone posts an account name or asks about an open item, reply even if nobody tagged you. Stay out of scheduling and social chatter.

Claude saves the line to the channel's notes and weighs it when deciding whether to reply.
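One way to picture that decision is the rough sketch below. It is a mental model, not how Claude works: Claude weighs each message, while this toy swaps in plain keyword matching. ReplyNote, should_reply, and the sample phrases are made up for illustration.

```python
from dataclasses import dataclass


@dataclass(frozen=True)
class ReplyNote:
    """Hypothetical stand-in for the line saved to the channel's notes."""

    pick_up: tuple[str, ...]   # lowercase phrases that deserve an untagged reply
    stay_out: tuple[str, ...]  # lowercase phrases to leave alone


def should_reply(text: str, auto_replies_on: bool, note: ReplyNote) -> bool:
    """Toy model for an untagged message: keyword matching replaces Claude's judgment."""
    if not auto_replies_on:
        return False  # untagged replies need the channel setting turned on
    lowered = text.lower()
    if any(phrase in lowered for phrase in note.stay_out):
        return False  # the line says to stay out of these
    return any(phrase in lowered for phrase in note.pick_up)


# Hypothetical account name and phrases, modeled on the message above.
NOTE = ReplyNote(
    pick_up=("acme corp", "open item"),
    stay_out=("reschedule", "lunch"),
)
```

The useful part is the shape: a good line names both what to pick up and what to leave alone.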

When Claude's untagged replies add value

You decide how proactive Claude is. Give it a job in the channel that says which messages to pick up, or simply tell it to chime in whenever it has something useful. A few common cases:

  • A support or feedback channel: Questions come in, and Claude answers them from the channel’s knowledge base. Nobody has to tag Claude first, so the person asking gets an answer immediately.
  • A reference or policy channel: Someone asks “what’s the onboarding process?” and Claude answers from the policy doc, with no tag needed.
  • A project channel: Someone asks “what did we decide about the API?” and Claude finds the decision and answers. Someone asks “how does that affect the mobile work?” and Claude connects the two, which speeds up the conversation without anyone asking it to join.
  • An incident channel: Claude reads the incoming reports, spots a pattern, and flags it for the team without anyone needing to tag it.

Give Claude a standing responsibility in a channel

Beyond replying to one message at a time, you can hand Claude a job or standing responsibility. Instead of waiting for someone to ask, Claude works toward a larger goal on its own. It decides what needs doing and acts on it over days or weeks.

Here are a few shapes this takes:

  • Coordination work: A launch or event with many threads. Claude reads where decisions land, keeps trackers updated, reminds owners as dates approach, and flags what has slipped.
  • Owning an outcome: A specific thing you want to accomplish or maintain, like a queue under a day old or a migration finished by quarter end. Claude watches what affects it, acts on what it can move, and brings you the parts that need a decision, along with a recommendation.
  • Continuity through change: Work that runs for months while people rotate. Claude remembers what was decided and why, answers "where did we land on this," and points out when a new proposal contradicts an earlier call.
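To make "owning an outcome" concrete, here is a minimal sketch of the queue case: watch item age, act on what can be moved, and escalate the rest with a recommendation. It illustrates the kind of rule you might write into the job, not what Claude runs. Item, review_queue, and the 18-hour warning threshold are assumptions.

```python
from dataclasses import dataclass
from datetime import datetime, timedelta

# Assumption: step in at 18 hours so items are handled before they are a day old.
WARN_AT = timedelta(hours=18)


@dataclass(frozen=True)
class Item:
    """Hypothetical queue entry."""

    title: str
    opened: datetime
    needs_decision: bool
    recommendation: str = ""


def review_queue(items: list[Item], now: datetime) -> tuple[list[str], list[str]]:
    """Split aging items into (handle directly, bring to a person), oldest first."""
    handle: list[str] = []
    escalate: list[str] = []
    for item in sorted(items, key=lambda entry: entry.opened):
        if now - item.opened < WARN_AT:
            continue  # still young enough, so keep watching
        if item.needs_decision:
            escalate.append(f"{item.title}: {item.recommendation}")
        else:
            handle.append(item.title)
    return handle, escalate
```

When you write the job, the line between those two lists is the part worth spelling out: what Claude can move on its own and what needs a person.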

Start by documenting your standard process, then give it to Claude with automatic replies on. Claude gets sharper at the job as it runs.

Claude saves the job to the channel's notes. Once it works the way you want, add it to the channel's instructions from the Configure link. Instructions outrank memory (lesson 6).
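A small sketch of what "outrank" means in practice, assuming guidance could be filed by topic. That filing is a simplification: real notes and instructions are written in prose, and the effective_guidance helper and sample entries are hypothetical.

```python
def effective_guidance(memory: dict[str, str], instructions: dict[str, str]) -> dict[str, str]:
    """Hypothetical merge: on a shared topic, instructions replace memory."""
    # In a dict display, entries unpacked later overwrite earlier ones.
    return {**memory, **instructions}


# Hypothetical entries, keyed by topic (assumption).
memory = {"tracker": "update daily", "scheduling": "reply when asked"}
instructions = {"scheduling": "stay out"}

guidance = effective_guidance(memory, instructions)
```

In this model, memory still fills in topics the instructions do not cover, and moving a proven job into the instructions keeps a conflicting note from overriding it.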

The Building Effective Human-Agent Teams course covers how assigning clear roles to people and to Claude affects results, and how to manage a hand-off like this as a team. When you delegate at this level, it helps to think about how the instruction is written and what Claude should own (lessons 9 and 10).

Turn untagged replies off or on

If a channel gets noisy, first try giving Claude more specific instructions. If you need more control, send one of these messages:

  • Turn it off: @Claude only respond when someone @-mentions you.
  • Refine what Claude responds to: @Claude answer questions about our decisions and the work we’re doing. Skip scheduling.
  • Quiet one thread (send this in that thread): @Claude only respond when I @-mention you.

The first message changes the channel's Respond automatically setting for everyone, and the second refines it through the channel's notes. Claude confirms the change. You can also find Respond automatically in the channel's settings, and !mute in a thread quiets that thread only (!unmute reverses it). If your organization limits who can change a channel's settings, ask whoever manages Claude Tag for the channel.
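These controls differ mainly in scope. The sketch below models that for untagged replies only, under stated assumptions: the Channel class, its methods, and the thread names are hypothetical and are not a Claude Tag API.

```python
from dataclasses import dataclass, field
from typing import Optional


@dataclass
class Channel:
    """Hypothetical model of where each control applies."""

    respond_automatically: bool  # channel-wide, affects everyone
    notes: list[str] = field(default_factory=list)  # guidance on which messages to answer
    muted_threads: set[str] = field(default_factory=set)  # per-thread quiet list

    def mute(self, thread: str) -> None:
        self.muted_threads.add(thread)  # stands in for !mute in that thread

    def unmute(self, thread: str) -> None:
        self.muted_threads.discard(thread)  # stands in for !unmute

    def may_reply_untagged(self, thread: Optional[str] = None) -> bool:
        """True if an untagged reply is allowed here; notes then guide which ones."""
        return self.respond_automatically and thread not in self.muted_threads


channel = Channel(respond_automatically=True)
channel.notes.append("Skip scheduling.")  # refines, does not switch anything off
channel.mute("budget-thread")  # quiets one thread, leaves the rest alone
```

Reach for the narrowest control that solves the problem: a note or a muted thread before the channel-wide switch.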

To learn more, see “Turn automatic replies on or off.”

Practice

Try it

Tell one channel what is worth replying to

In a channel where Claude has a written job, or one with only you and Claude · 10 minutes

  1. Write the line: which messages deserve an untagged reply, and what to stay out of.
  2. Send it as @Claude remember for this channel: ….
  3. Post one untagged message the line covers and one it excludes, and see which Claude answers.

Done when: Claude's next untagged reply fits your line.

Before you move on

Key takeaway: a channel with one job makes a useful specialist, and a specialist can join in without a tag.

After practicing: you will have given Claude one line about what is worth replying to in a channel and seen an untagged reply that fits it.