Put recurring work on a schedule

Lesson 8 · 10 min

In this lesson

By the end, you’ll be able to:
  • Set up a routine in one message with day, time, and format
  • Shape a routine by replying to its first post
  • List, change, pause, or stop the routines in a channel

Some work should happen repeatedly, on a schedule you choose, without you having to ask each time. That might be a weekly report built from your team's tools, or a daily check that posts only when something needs attention.

Claude can run recurring work as routines: tell it once what the work is and when to run it. Instead of waiting for a mention, it runs the work on that schedule and posts the results in the channel.

Types of routines:

  • Weekly or daily reports: A status digest, a summary of decisions made, a list of what's blocked or waiting.
  • Continuous monitoring: Watch a channel or repository for specific changes. When Claude finds something, it posts an alert or summary in the routine's channel.
  • Regular checks: Review what's pending, flag anything overdue or at risk, surface patterns that matter.

Instead of tagging Claude for the same task every week, you set it up once and it runs without you. Claude can keep watch over the channels and tools no one on the team has time to check.

How to set one up

Write one message that says what Claude should read, what to look for, what to post, and when. A routine runs with the tools connected to the channel, so it can compare sources and post only what needs someone's attention:

@Claude every weekday at 9am, compare the onboarding tracker with what was said in this channel yesterday, and post only what needs attention: anything overdue, and anything the thread says has slipped that the tracker still shows on time. Name the owner, link the message, and suggest a next step. If nothing needs attention, post nothing.

On a quiet day this routine posts nothing, so a post from it always means there is something to look at.
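
You don't need any code to set up a routine, but spelling out the rule can help you write a precise message. Here is a rough sketch of the "post only what needs attention" rule from that example. It is an illustration, not how Claude works internally: the Task fields, the build_post function, the sample data, and the wording of each next step are all hypothetical, and it assumes the slipped items have already been picked out of yesterday's messages.

```python
from dataclasses import dataclass
from datetime import date
from typing import Optional


@dataclass
class Task:
    """Hypothetical row from the onboarding tracker."""
    name: str
    owner: str
    due: date
    done: bool = False


def build_post(tasks: list[Task], slipped: dict[str, str], today: date) -> Optional[str]:
    """Return the text to post, or None when nothing needs attention.

    Assumption: `slipped` maps a task name to the link of the message
    that said the task has slipped.
    """
    lines = []
    for task in tasks:
        if task.done:
            continue  # finished work never needs attention
        link = slipped.get(task.name)
        if task.due < today:
            # Overdue according to the tracker itself.
            line = f"{task.name} ({task.owner}): overdue since {task.due}. Next: confirm a new date."
        elif link:
            # The channel says it slipped, but the tracker still shows it on time.
            line = f"{task.name} ({task.owner}): slipped, tracker shows on time. Next: update the tracker."
        else:
            continue  # on time and nobody flagged it
        if link:
            line += f" See {link}"  # link the message when there is one
        lines.append(line)
    # An empty list means a quiet day, so nothing gets posted.
    return "\n".join(lines) if lines else None


# Hypothetical sample data.
tracker = [
    Task("Laptop setup", "Ana", date(2025, 3, 3)),
    Task("Badge request", "Ben", date(2025, 3, 10)),
    Task("Intro call", "Cy", date(2025, 3, 12)),
]
post = build_post(tracker, {"Badge request": "link-to-message"}, date(2025, 3, 5))
if post is not None:
    print(post)
```

With this sample data, the laptop setup is flagged as overdue, the badge request is flagged as slipped, and the intro call is left out. The "post nothing" case is its own explicit outcome, which is why it is worth stating in your message too.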

When the first result arrives, reply in that thread with what you want different. Claude reads your feedback, learns from it, and applies it to every run that follows. Treat that first post as a draft: a little shaping early keeps the routine useful and worth reading rather than one more message the channel scrolls past.

Check or change what is scheduled

Routines belong to the channel. Each one posts there for everyone to see, and anyone in the channel can list or change them:

  • List: ask "@Claude what routines do you have set up in this channel?" or send "@Claude !scheduled".
  • Change or pause: describe the change, such as "pause the Monday digest until I say I'm back."
  • Stop: name the routine, such as "stop the Friday status."

A routine keeps running even if the person who set it up leaves the channel or the organization, and anyone still in the channel can pause or stop it.

Practice

Try it

Put one small task on a schedule

In your workspace · 5 minutes

  1. Pick something small you ask for every week.
  2. Send it in one message: what to read, what to post, when (day and time), the format, and what to do when there is nothing to report.
  3. Ask "@Claude what routines do you have set up in this channel?" to confirm.
  4. When the first post lands, reply in its thread with one change.

Done when: the routine list matches what you intended, and the first post's thread includes your change.

Before you move on

Key takeaway: work that recurs can run without anyone asking.

After practicing: You will have one routine listed in a channel, with its first post adjusted from the thread.