How Claude learns, and how to give feedback
As you work with Claude in a channel, it learns from your feedback, and most of the time giving feedback is as easy as telling Claude. What you tell Claude goes to one of two places: memory or channel instructions.
| | Memory | Channel instructions |
|---|---|---|
| Who writes it | Claude, on its own or when asked | A person, deliberately |
| Where it is edited | By talking to Claude in the channel (Owners can also edit notes in admin settings) | The channel’s settings (Configure, under any reply) |
| Best for | Context Claude learns as it goes (preferences, conventions, owners, corrections), and rules you are trying out | Rules that must hold in every thread: purpose, tone, when to reply, never do X, who to escalate to |
| Precedence | Advisory; instructions outrank it | Read in every new thread; outranks memory |
For a deeper dive on what Claude learns, see what Claude remembers.
Memory
Claude's memory is a set of notes, called memory notes, that Claude can use in later threads. When Claude learns something that should still apply after the current thread, such as a preference, a convention, who owns what, or a correction, Claude writes a note on its own. Anyone in the channel can also ask Claude to add, correct, or remove a note. There are two kinds of memory notes, channel notes and workspace notes, described below.
- How to use it: say `@Claude remember for this channel: …` for things that matter, such as corrections, preferences, and the reason behind a decision. Corrections are valuable feedback that helps Claude's work in this channel improve over time.
- Channel notes: notes for one channel. Claude uses them in later threads in that channel only. Every public and private channel has its own, and a DM has its own notes for you alone.
- Workspace notes: notes for the whole workspace, such as an organization-wide naming rule. Claude is designed to save there only what is useful in every channel and what no channel would mind everyone in the workspace reading. Claude adds them only from public channels and can use them in every channel, private ones included. See what Claude remembers.
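
The two scopes can be pictured as a small model. This is a minimal sketch for building intuition, not how Claude actually stores notes: the `Memory` class, its methods, the channel names, and the sample notes are all hypothetical, and DMs are left out for simplicity.

```python
from dataclasses import dataclass, field


@dataclass
class Memory:
    """Hypothetical model of note scope; not a real Claude API."""

    channel_notes: dict[str, list[str]] = field(default_factory=dict)
    workspace_notes: list[str] = field(default_factory=list)

    def add_channel_note(self, channel: str, note: str) -> None:
        # A channel note is stored under one channel only.
        self.channel_notes.setdefault(channel, []).append(note)

    def add_workspace_note(self, note: str, source_is_public: bool) -> None:
        # Workspace notes are added only from public channels.
        if not source_is_public:
            raise ValueError("workspace notes come from public channels only")
        self.workspace_notes.append(note)

    def visible_in(self, channel: str) -> list[str]:
        # Any channel, public or private, can use the workspace notes
        # plus its own notes, but not another channel's notes.
        return self.workspace_notes + self.channel_notes.get(channel, [])


# Hypothetical channel names and notes.
memory = Memory()
memory.add_channel_note("billing-bugs", "Label bugs from-chat.")
memory.add_workspace_note("Name projects in lowercase.", source_is_public=True)

print(memory.visible_in("billing-bugs"))
# ['Name projects in lowercase.', 'Label bugs from-chat.']
print(memory.visible_in("leads-private"))
# ['Name projects in lowercase.']
```

The private channel picks up the workspace naming rule but never sees the billing channel's note.
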
How to keep memory useful over time
Claude keeps adding notes as it works, so notes can go out of date as your organization changes. At any time, you can ask Claude to show, correct, or update them:
- To see what it has picked up: `@Claude what do you remember about this channel?`
- If something is wrong, correct it: `@Claude remember for this channel: [corrected version]`
- If something is stale, prune it: `@Claude that’s outdated, forget the entry about [topic].`
Owners of your Claude organization can also view, edit, and delete a channel's notes and the workspace notes in Claude Tag's admin settings on claude.ai.
Channel instructions
Channel instructions are the rules a person writes for the channel. Claude reads them in every new thread, and they outrank memory. They are guidance Claude follows closely, not a hard lock: for anything that must never happen, use a setting or an access control rather than a sentence.
- Good uses: the channel's purpose; what to pick up without being tagged; tone and length; which sources to answer from; where to file things.
- How to use them: select the Configure link under any Claude reply to open the channel's settings page.
  - By default, anyone in the channel who is a member of your Claude organization can edit the instructions and the Respond automatically setting on that page. The Respond automatically setting controls whether Claude replies without being tagged.
  - An admin can make the page read-only for members.
  - Connections are listed on the page too, but only admins and channel managers can add them.
  - If something you need is locked, ask whoever manages Claude Tag for your channel.
  - Instruction edits apply to new threads, so test in a fresh one.
- For more: see how to set channel instructions.
You will see the whole page, with what sits beside the instructions, in lesson 10.
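
To see why an instruction edit should be tested in a fresh thread, recall that Claude reads the instructions in every new thread and that edits apply to new threads. The sketch below illustrates that; the `Channel` and `Thread` classes and the sample rules are hypothetical, not Claude's implementation.

```python
from dataclasses import dataclass


@dataclass(frozen=True)
class Thread:
    """Hypothetical thread holding the instructions it started with."""

    instructions: str


@dataclass
class Channel:
    """Hypothetical channel with editable instructions."""

    instructions: str

    def start_thread(self) -> Thread:
        # Instructions are read in every new thread; edits apply to new threads.
        return Thread(self.instructions)


channel = Channel("Keep replies under six lines.")
old_thread = channel.start_thread()

# Someone edits the instructions on the settings page.
channel.instructions = "Keep replies under three lines."
new_thread = channel.start_thread()

print(old_thread.instructions)  # Keep replies under six lines.
print(new_thread.instructions)  # Keep replies under three lines.
```

Under this model, retrying in the old thread would make a working edit look as if it had no effect.
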
Example channel instructions for a bug triaging channel:
This channel triages customer bug reports for the billing service.
When a new message contains an error ID, start a thread:
- look the error up in the monitoring tool
- link the dashboard
- propose an owner
Otherwise stay quiet unless tagged.
Keep replies under six lines; link to logs rather than pasting them.
File confirmed bugs in the tracker with the label from-chat.
Investigation is read-only; never touch production.

Memory can hold a rule too; it just holds it more loosely than instructions do. Some feedback, like formatting and voice rules, can live in either place. To try a rule out quickly, tell Claude "keep replies under six lines" in the channel: Claude saves the rule to memory and follows it.
To recap
Memory holds what Claude learns as it goes and the rules you are trying out. Channel instructions hold the rules that have proven themselves and must apply in every thread. When a rule you tried in memory has settled, move it to the channel's instructions. If you don't have edit access to the instructions, ask whoever manages Claude Tag for the channel to promote it.
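
Precedence and promotion can be sketched together. This is a rough mental model that assumes each rule is keyed by a single topic; the `effective_rules` and `promote` helpers and the sample rules are hypothetical, and in practice both memory and instructions are plain-language guidance rather than lookup tables.

```python
def effective_rules(
    memory: dict[str, str], instructions: dict[str, str]
) -> dict[str, str]:
    """Hypothetical helper: instructions win where both cover a topic."""
    return {**memory, **instructions}


def promote(
    topic: str, memory: dict[str, str], instructions: dict[str, str]
) -> None:
    """Hypothetical helper: move a settled rule from memory to instructions."""
    instructions[topic] = memory.pop(topic)


# Assumption: one rule per topic; the sample rules are illustrative.
memory = {"length": "under six lines", "tone": "casual"}
instructions = {"tone": "plain and brief"}

# The tone instruction outranks the tone note; the length note still applies.
before = effective_rules(memory, instructions)
print(before)  # {'length': 'under six lines', 'tone': 'plain and brief'}

# The length rule has settled, so it moves into the instructions.
promote("length", memory, instructions)
print(instructions["length"])  # under six lines
```

After promotion, a later memory note about length would no longer override the rule in this model.
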
Improving Claude's results
Now that you know how memory and instructions work, you can usually spot the cause when Claude's results are not what you expected. Each cause has a fix:
| If you notice | Likely cause | What to do |
|---|---|---|
| Replies feel thin or generic | Claude lacks access to the tools your work lives in | Ask whoever manages Claude Tag for the channel to connect those tools to this channel. Your own connectors can cover your requests, where that option is available to your organization. |
| Claude answers things it should leave alone | Claude lacks clarity on its job or role in this channel | Give Claude a job in channel instructions |
| The same correction keeps coming up | It was said once in a thread, without saying it was for the channel going forward | Say “remember for this channel” |
| Claude doesn’t respond in this channel | It is not turned on for this channel | Ask whoever manages Claude Tag to turn it on here (see when Claude responds) |
Practice
Try it
Save a pattern and see how it shapes Claude's work
In your workspace · 5 minutes
- Ask `@Claude what do you remember about this channel?` to see what it has already learned.
- Pick one task your team does regularly. Work with Claude on it and notice where its approach doesn't match how your team actually thinks.
- Name the principle it missed: "We always check what we shipped before recommending something new." "We prioritize by impact to retention, not just effort."
- Save it to memory: `@Claude remember for this channel: [pattern]`.
- Give Claude similar work again in a new thread. If the change doesn't land right, update the memory or try a different way of stating it.
Done when: you've added something to memory and watched how Claude's next answers shift.
Before you move on
Key takeaway: say it in the channel; promote what must hold every time into instructions.
After practicing: You will have saved one correction to the channel's notes and seen it show up in Claude's next answer, and you will know whether you can edit this channel's instructions.