After the course, work through this checklist with one of your channels in mind, ideally the one where your team hands Claude the most work. Tick what you and your team already do with Claude there; it is fine if you have not gotten to everything yet. Each "no" shows one thing to try and the lesson that covers it. Once every row is answered, the checklist builds a message you can post to Claude in that channel so it can help you get started on the rest.
Check one channel, habit by habit
Next resources
- For anyone: Tasks to try with Claude Tag in your workspace, Best practices for working with Claude Tag, and the use cases by channel type.
- For your team lead: the Building Effective Human-Agent Teams course.
- For whoever sets Claude Tag up for your channels: customize Claude Tag for the workspace and connect your team's tools.
Before you move on
Key takeaway: the habits belong to the team, not to one person; check them together, and write the outcome down where Claude can read it.
After practicing: you will have answered the checklist for one channel and posted the message that starts work on the first gap.