What Claude Tag is and how it works
Claude Tag is Claude added to your team's Slack workspace as a member. Once you, a teammate, or an admin adds it to a channel, you can tag Claude in a message there and Claude replies in that message's thread. Claude reads the channel before it answers, it can use the tools connected to the channel, and everyone in the channel can see and join the exchange.
Beyond answering one request, Claude can run routines on a schedule (lesson 8), act on a standing responsibility when something happens in the channel, and answer the kinds of untagged messages you name (lesson 7).
What is different from Claude in a chat
Because Claude is a member of the channel, working with it there differs in a few ways from chatting with Claude on your own.
What it looks like
Reply in the thread to add context or change course; Claude reads every reply there, so you do not need to tag it again. Configure, which appears under each of Claude's replies, opens the channel's settings.
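If it helps to see it as a rule, here is a minimal sketch of which messages get Claude's attention in a channel where it has been added and turned on: a tag, a reply in a thread it is already part of, or an untagged message of a kind you named. This is a mental model, not how Claude Tag is built. The names `Message`, `gets_attention`, `thread_id`, and `kind`, the plain-text check for "@Claude", and the sample values are all hypothetical, and scheduled routines and standing responsibilities are left out.

```python
from dataclasses import dataclass
from typing import Optional, Set


@dataclass(frozen=True)
class Message:
    """Hypothetical stand-in for a channel message (not a Slack API type)."""
    text: str
    thread_id: Optional[str] = None  # set when the message is a thread reply
    kind: Optional[str] = None       # assumed label, e.g. "bug report"


def gets_attention(message: Message,
                   claude_threads: Set[str],
                   named_kinds: Set[str]) -> bool:
    """Hypothetical rule: does this message get Claude's attention?"""
    # Case 1: the message tags Claude (simplified to a substring check).
    if "@Claude" in message.text:
        return True
    # Case 2: a reply in a thread Claude is already part of needs no new tag.
    if message.thread_id in claude_threads:
        return True
    # Case 3: an untagged message counts only if its kind was named.
    return message.kind in named_kinds


# Made-up sample values for illustration.
threads = {"t1"}
kinds = {"bug report"}
print(gets_attention(Message("@Claude what shipped this week?"), threads, kinds))  # True
print(gets_attention(Message("Only the mobile app", thread_id="t1"), threads, kinds))  # True
print(gets_attention(Message("Lunch at noon?"), threads, kinds))  # False
```

In this sketch, the second message needs no tag because it continues a thread Claude has already joined.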
What Claude can do, with and without tools
Claude does more than reply in the thread. It can take action directly in your team's tools and in your own (lessons 2 and 3). Even with no tools connected, Claude can already do useful work wherever it has been added.
Where you can work with Claude
You can work with Claude across your workspace:
- A DM: between you and Claude (lesson 2).
- A public channel: open to anyone on the team (lesson 3).
- A private channel: for a specific group (lesson 4).
Claude itself is the same in all three. What changes is who can join the work, what Claude can reach, and where it keeps what it learns. The next three lessons cover each one, and lesson 5 helps you choose among them.
Try it
Add Claude to one channel and check that it replies
In your workspace · 5 minutes
- In a channel you already work in, type /invite @Claude in the message box.
- Tag Claude with any short question about the channel's recent work.
- If no reply comes, ask whoever manages Claude Tag for the channel to turn Claude on for it, then try again.
Done when: Claude has replied in the channel, and its answer draws on something already posted there.