Write a request Claude can work with

Lesson 9 · 15 min

In this lesson

By the end, you’ll be able to:
  • Set Claude up for success before you send a request
  • Write a request Claude can succeed with
  • Verify Claude's output and give feedback that improves its future work

You have now seen Claude reply on its own, run work on a schedule, and keep going while you are away, which means you can hand it larger jobs than a single question. Those jobs call for a different kind of instruction than a one-off ask does.

When you hand Claude a task or a responsibility rather than a question, think about what Claude would need to understand the work well enough to know when to step in, when it is done, and how to decide something when you are not around. This lesson walks through choosing the work, writing that request, and what to expect while Claude carries it out.

Step 1: Pick the work

Before you write, think through what you want, what Claude can access, and how you'll know if it worked.

  • Shift from step-by-step thinking to outcome thinking: Picture delegating to someone who understands your workspace completely. What would you ask them to pull together or figure out?
  • Consider the inputs your task needs and make sure Claude can reach them: Does it have access to the tools, files, and threads the work depends on? If you're unsure, ask "@Claude what can you access from this channel?" If Claude doesn't have what it needs, either move the task to a channel that has that access or ask your admin to connect the tool (lesson 5).
  • Think about who can see the work: Check that the channel's audience is appropriate for the task. Sensitive work belongs in a private channel (lesson 4).
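
The access and visibility checks above amount to comparing what the task needs with what Claude says it can reach. Here is a minimal sketch of that comparison in Python. The preflight function and all of the source names are hypothetical; you would fill in the sets yourself from your task and from Claude's answer.

```python
# Hypothetical helper: not a Claude feature, just the checks written as code.
def preflight(needed, reachable, sensitive, private_channel):
    """Return the issues to fix before sending the request."""
    # Anything the task needs that Claude did not list is a gap in access.
    issues = [
        f"No access to {item}: move the task or ask your admin"
        for item in sorted(needed - reachable)
    ]
    # Sensitive work should not run where the wider workspace can read it.
    if sensitive and not private_channel:
        issues.append("Sensitive work: move it to a private channel")
    return issues


# Hypothetical example data.
needed = {"#support-escalations", "ticket tracker", "roadmap doc"}
reachable = {"#support-escalations", "roadmap doc"}

for issue in preflight(needed, reachable, sensitive=True, private_channel=False):
    print(issue)
# No access to ticket tracker: move the task or ask your admin
# Sensitive work: move it to a private channel
```

An empty list means both checks pass and you can move on to writing the request.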

Step 2: Write the request

  • State the goal, then the process that matters: Say what you're trying to accomplish and why, what a good result looks like, and where it will go. Add the steps or constraints you care about; for the details you didn't spell out, knowing the intent lets Claude make good calls.
  • Point to the inputs you want Claude to use in the task: Claude can read the channel, search the workspace, and use the channel's connections or attached files. If you have an example of a good result, link or paste it, or tell Claude where to find it.
  • Build in a way to check Claude's work: Once you know what success looks like, decide how you will tell whether Claude got it right. For example, give it a rubric for a good result, ask it to link its sources, or ask it to separate what it verified from what it inferred.
  • Tell Claude what to prioritize: State what you care about in a good response, such as the audience, the level of polish, what to avoid, or which decisions to bring back to you. When Claude faces a choice you didn't expect, these priorities steer its judgment.
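
One way to make sure a request covers all four parts is to treat it as a small template. This is a sketch only: the build_request function, the labels, and the example task and channel names are hypothetical, and the same four parts work just as well written as ordinary sentences.

```python
# Hypothetical helper: the labels are illustrative, not a required format.
def build_request(goal, inputs, check, priorities):
    """Assemble a message to paste into the channel; fail if a part is blank."""
    parts = {
        "Goal": goal,
        "Inputs": inputs,
        "How to check": check,
        "Prioritize": priorities,
    }
    missing = [label for label, text in parts.items() if not text.strip()]
    if missing:
        raise ValueError("Missing: " + ", ".join(missing))
    # One labeled line per part, after the mention.
    lines = [f"{label}: {text}" for label, text in parts.items()]
    return "@Claude\n" + "\n".join(lines)


# Hypothetical example task.
request = build_request(
    goal="Summarize last month's escalations so we can pick what to fix first.",
    inputs="Threads in #support-escalations and the attached export.",
    check="Link each source; separate what you verified from what you inferred.",
    priorities="Readers are team leads. Keep it short and bring ranking ties to me.",
)
print(request)
```

The blank-part check is the useful piece: if you can't fill in one of the four lines, Claude will have to guess at it.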

For some tasks, you may want to write the request differently:

  • For big, complex tasks that need planning, ask Claude to propose an outline of its plan so you can align on an approach before it starts.
  • When the work is exploratory or ambiguous, say so. Give Claude the question and why it matters, then leave room for it to propose a few directions before deciding how to execute.
  • For proactive or scheduled work, tell Claude what it owns and where you decide. One way to do this is to set a north star: a person posts one ambitious, measurable goal in a channel Claude reads and pins it there. Claude in that channel can then propose work toward the goal on its own.
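
Each of these adjustments can be as small as one extra line in the request. The sketch below shows one possible wording for each case; the sentences, the keys, and the adjust function are all assumptions for illustration, so reword them to fit your work.

```python
# Hypothetical wording for each kind of task; adapt it to your own voice.
ADJUSTMENTS = {
    "complex": "Before you start, outline your plan and wait for my reply.",
    "exploratory": "This is open-ended. Propose a few directions before executing.",
    "proactive": "You own the draft. Bring any decision to publish back to me.",
}


def adjust(request, kinds):
    """Append one extra line to the request for each kind that applies."""
    return "\n".join([request] + [ADJUSTMENTS[kind] for kind in kinds])


# Hypothetical example: a task that is both large and ambiguous.
message = adjust("@Claude why did sign-ups dip last month?", ["complex", "exploratory"])
print(message)
```

A task can fit more than one case, which is why the function accepts a list.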

To learn how to set up and run a human-agent team, see the Building Effective Human-Agent Teams course. For examples, see use cases of what Claude can do.

Step 3: Let Claude work

Claude reacts to your message and posts a short note that it has started. It keeps working without you, and if the task is in a channel, anyone there can jump in to add context or adjust Claude's plan. Everything stays in the thread, so anyone can pick up where you left off.

You'll see:

  • A progress checklist, edited in place: A longer task gets one message that Claude updates as it works. Those edits send no notification, so look for items ticked off since you last checked, or say in your request that you want a message at the bigger decision points and Claude will post one in the thread.
  • A new reply when Claude needs you or has a result: A question, a problem it cannot solve alone, or the finished work. Claude waits for your answer to a question.
  • Quiet stretches, which usually mean Claude is working: If the work gets blocked, Claude generally says so in a reply rather than going silent.

Editing a message you already sent has no effect; send a new reply instead. Each top-level message starts a new task for Claude. Keep separate tasks in different threads, but remember that Claude's channel notes apply to every thread in the channel.
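
These rules are easier to remember as a toy model. The Channel class below is hypothetical and is not how Claude is built; it only mirrors the behavior described above, and it leaves out the fact that Claude can also read the channel and search the workspace.

```python
from dataclasses import dataclass, field


# Hypothetical toy model of the rules, not a real API.
@dataclass
class Channel:
    notes: list = field(default_factory=list)    # shared by every thread
    threads: list = field(default_factory=list)  # one message list per task

    def post(self, text):
        """A top-level message starts a new task; return its thread index."""
        self.threads.append([text])
        return len(self.threads) - 1

    def reply(self, thread, text):
        """A reply adds to the task in that thread."""
        self.threads[thread].append(text)

    def edit(self, thread, text):
        """An edit has no effect on the task, so nothing is recorded."""

    def instructions(self, thread):
        """What steers one task: the channel notes plus its own thread."""
        return self.notes + self.threads[thread]


channel = Channel(notes=["Link your sources"])
report = channel.post("Draft the weekly report")
audit = channel.post("Audit open tickets")
channel.edit(report, "Draft the monthly report")   # ignored
channel.reply(report, "Make it monthly instead")   # picked up

print(channel.instructions(report))
# ['Link your sources', 'Draft the weekly report', 'Make it monthly instead']
print(channel.instructions(audit))
# ['Link your sources', 'Audit open tickets']
```

The reply changes only the report task, while the note reaches both.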

Step 4: Review the result

Review Claude's work before you use it, and look more closely when more is at stake. A result in a thread arrives without the dashboards or documents you would usually check it against. Because you built verification into the request, you can follow the links, files, or queries it cited to see how it reached its answer.
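
As a sketch of where to look first, assume your request asked Claude to start each finding with [verified] or [inferred] and to link its sources. Those tags, the needs_review function, and the example findings and link are hypothetical.

```python
import re


# Hypothetical convention: each finding starts with [verified] or [inferred].
def needs_review(result):
    """Return findings that are not both marked verified and linked."""
    flagged = []
    for raw in result.splitlines():
        line = raw.strip()
        if not line:
            continue  # skip blank lines
        verified = line.startswith("[verified]")
        linked = re.search(r"https?://\S+", line) is not None
        if not (verified and linked):
            flagged.append(line)
    return flagged


# Made-up findings, for illustration only.
result = """
[verified] Login errors led the escalations: https://example.com/thread
[verified] Billing questions came second
[inferred] The spike followed the latest release
"""

for finding in needs_review(result):
    print(finding)
# [verified] Billing questions came second
# [inferred] The spike followed the latest release
```

This only sorts your attention. A linked finding can still be wrong, so open the links that matter most.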

If a result needs adjusting, read Claude's checklist to see what it actually did, then match the fix to the cause:

  • If Claude looked in the wrong place or couldn't reach the right one, move the task to a channel with that tool or ask your admin to connect it.
  • If Claude's work is incomplete, ask which sources or channels it searched. It may have been blocked from sources you wanted it to use, or it may have stopped the task early.
  • If your request wasn't clear, rewrite it in a reply. Include what you want, the form the result should take, what to prioritize, and where to look.
  • If Claude missed a pattern your team follows, including how you check work, save the pattern to memory so everyone in the channel benefits going forward (lesson 6).

Try it

Run one real task through all four steps

In your workspace · 15 minutes

  1. Pick a task and confirm Claude can reach what it needs: "@Claude what can you access from this channel?"
  2. Write the request with the goal, where to look, a way to check, and what to prioritize, then send it in the channel where the material is.
  3. While it runs, reply in the thread to add one piece of context.
  4. Review the result against its links, then save one correction with "remember for this channel".

Done when: you have checked the result, and the channel's notes hold your correction.

Before you move on

Key takeaway: hand over a whole task with a goal, its inputs, and a way to check it; steer in the thread; check the result before you use it.

After practicing: You will have run one real task from request to reviewed result, and saved the correction it needed for next time.